# Clinical Trial Forecast

Estimate the probability that a registered clinical trial meets its goal. You give Claude the trial's NCT id, your question and a folder of source files. Claude returns a probability of success, a cited report and the simulation model behind the number. The skill runs in [Claude Science](https://claude.com/docs/claude-science/overview).

## How it works

A separate sub-agent does each step, so no agent checks its own work.

| Phase | What happens |
|---|---|
| 1. Registry | Ranks related trials from your records. |
| 2. Trial cards | Writes a fact card for each key trial from a 24-item checklist. A second agent checks the numbers. |
| 3. Research | Answers questions from your files and re-derives the key numbers. |
| 4. Model | Builds a Monte Carlo simulation, which a critic reviews. |
| 5. Report | Writes the report, then checks and corrects each headline claim. |
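An agent writes the phase 4 model for each trial. As a rough picture of the general idea, here is a minimal sketch, not the skill's code. It assumes a two-arm trial with a normally distributed endpoint. The function name and every number in it are made up.

```python
import random
from statistics import NormalDist


def simulate_success(n_sims=20_000, seed=1):
    """Hypothetical toy model: share of simulated trials that meet the endpoint."""
    rng = random.Random(seed)
    # Assumption: all inputs below are invented for illustration.
    prior_mean, prior_sd = 0.25, 0.15  # belief about the true effect, in SD units
    n_per_arm = 150
    alpha = 0.025  # one-sided significance level

    se = (2 / n_per_arm) ** 0.5  # standard error of a difference in means
    z_crit = NormalDist().inv_cdf(1 - alpha)

    wins = 0
    for _ in range(n_sims):
        true_effect = rng.gauss(prior_mean, prior_sd)  # uncertainty about the drug
        observed = rng.gauss(true_effect, se)  # sampling noise in the trial
        if observed / se > z_crit:
            wins += 1
    return wins / n_sims


print(simulate_success())
```

Each simulated trial draws a new true effect. That makes the result a probability of success averaged over plausible effects, rather than the power at one assumed effect.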

## What you need

- **Claude Science on Linux.** macOS is untested. Windows is not supported.
- **Delegation** turned on in the session settings menu.
- **Python 3 with numpy, scipy and pandas.** See [Dependencies](#dependencies).
- **Your own source files:**
  - ClinicalTrials.gov records as API v2 JSON: the trial's own record (required), and records of similar trials and of other drugs in the class.
  - Papers, protocols, analysis plans and regulatory reviews as text, Markdown or HTML. The run accepts PDF and Word files but cannot search them.

## Install

**For yourself.** In Claude Science, go to Settings > Skills > Add skill > Upload a skill. Choose the `clinical-trial-forecast-<version>.zip` file from this repository's releases.

**For your organization.** An admin uploads the same zip in claude.ai under Organization settings > Plugins & skills > Upload a skill. The Skills switch on the Policy tab must be on.

## Run it

**1. Make a run folder and add your files.**

```
mkdir -p ~/trial-forecast/uploads/records ~/trial-forecast/uploads/docs ~/trial-forecast/outputs
```

Copy records into `uploads/records/` and documents into `uploads/docs/`. To download one record:

```
curl -o ~/trial-forecast/uploads/records/NCT01234567.json "https://clinicaltrials.gov/api/v2/studies/NCT01234567?format=json"
```
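To download several records, you can loop over the same URL. This is a minimal sketch, not part of the skill. `record_url` and `download_records` are hypothetical names, and the 30-second timeout is an arbitrary choice.

```python
import re
import urllib.request
from pathlib import Path

API = "https://clinicaltrials.gov/api/v2/studies/{}?format=json"


def record_url(nct_id):
    """Hypothetical helper: build the API v2 URL for one trial."""
    if not re.fullmatch(r"NCT\d{8}", nct_id):
        raise ValueError(f"not an NCT id: {nct_id}")
    return API.format(nct_id)


def download_records(nct_ids, records_dir):
    """Hypothetical helper: save each record as <NCT id>.json."""
    folder = Path(records_dir).expanduser()
    for nct_id in nct_ids:
        # urlopen raises on an HTTP error, so no error page is saved as a record.
        # Assumption: 30 seconds is long enough for one record.
        with urllib.request.urlopen(record_url(nct_id), timeout=30) as response:
            (folder / f"{nct_id}.json").write_bytes(response.read())
```

For example, call `download_records(["NCT01234567"], "~/trial-forecast/uploads/records")` with your own list of ids.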

Copy the files rather than linking them: the run ignores symbolic links and hidden files. The run folder's full path may contain only letters, digits and `. _ - /`. Use a new run folder for each trial, because a run resumes from whatever it finds in `outputs/`.
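You can check these rules before you start. The sketch below is not the skill's own check, and `check_run_folder` is a hypothetical name. It assumes "letters" means ASCII letters and that Word files end in `.doc` or `.docx`.

```python
import re
from pathlib import Path


def check_run_folder(run_dir):
    """Hypothetical helper: list likely problems with a run folder."""
    root = Path(run_dir).expanduser().absolute()
    problems = []

    # Assumption: only ASCII letters count as "letters".
    if not re.fullmatch(r"[A-Za-z0-9._/-]+", str(root)):
        problems.append(f"path has a disallowed character: {root}")

    for path in sorted((root / "uploads").rglob("*")):
        if path.is_symlink():
            problems.append(f"ignored (symbolic link): {path.name}")
        elif path.name.startswith("."):
            problems.append(f"ignored (hidden): {path.name}")
        elif path.suffix.lower() in {".pdf", ".doc", ".docx"}:
            # Assumption: these extensions cover the PDF and Word files.
            problems.append(f"accepted but not searchable: {path.name}")

    outputs = root / "outputs"
    if outputs.is_dir() and any(outputs.iterdir()):
        problems.append("outputs/ is not empty, so the run would resume from it")
    return problems
```

An empty list from `check_run_folder("~/trial-forecast")` means it found none of these problems.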

**2. Make a project** in Claude Science and paste this into its custom instructions:

```
This project runs the clinical-trial-forecast skill.
If your first message begins "HOW THIS STEP IS RUN HERE", you are a helper (a sub-agent): do what that message says and skip the rest of this note.
- Every helper the skill's workflow script hands you is done by a sub-agent, never by you. Treat the loop in SKILL.md part B, step 6, as the task itself.
- Sub-agents reach files by absolute path only.
- Stop only processes you started, by their PID. Never use pkill -f or killall.
- Do not ask me questions. Go straight through the skill's phases.
```

**3. Start a session with Delegation on and send this request**, filled in:

```
Run the clinical-trial-forecast skill: read its SKILL.md, part B, and follow it.

RUN SETTINGS
Run folder: <the full path of your run folder, for example /home/you/trial-forecast>
Size: test
Files: in uploads/: records/ holds <how many> ClinicalTrials.gov records (the trial's own among them); docs/ holds <how many and what kind of> documents
Data access allowed: files only
Concurrency: at most 8 helpers at once, 16 at full size

TRIAL
<the NCT id>

QUESTION (the person's request, verbatim)
Goal: <what you want estimated>
What counts as success: <for example, the trial meets its primary endpoint as pre-specified>
Decision the forecast informs: <what you will do with the number>
Audience: <who reads the report>

BACKGROUND (confidential, supplied by the person; optional)
none
```
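If you have many files, a short script can draft the `Files:` line. This is a minimal sketch, and `files_line` is a hypothetical name. It assumes one record per JSON file and no subfolders, and it uses the file extension as the kind of document.

```python
from collections import Counter
from pathlib import Path


def files_line(run_dir):
    """Hypothetical helper: draft the Files line of the request."""
    uploads = Path(run_dir).expanduser() / "uploads"

    def usable(folder):
        # Skip what the run ignores: symbolic links and hidden files.
        # Assumption: files sit directly in the folder, not in subfolders.
        return [
            p for p in (uploads / folder).iterdir()
            if p.is_file() and not p.is_symlink() and not p.name.startswith(".")
        ]

    # Assumption: each JSON file holds exactly one record.
    records = [p for p in usable("records") if p.suffix.lower() == ".json"]
    kinds = Counter(p.suffix.lower().lstrip(".") or "other" for p in usable("docs"))
    docs = ", ".join(f"{n} {kind}" for kind, n in sorted(kinds.items())) or "no"
    return (
        f"Files: in uploads/: records/ holds {len(records)} ClinicalTrials.gov "
        f"records (the trial's own among them); docs/ holds {docs} documents"
    )
```

Treat the result as a draft. Words such as "papers" or "protocols" describe your documents better than extensions do.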

When the app asks for access to the run folder, choose Read & write. Stay nearby for the first few minutes, and refuse any request for another folder or a website you did not expect. A files-only run needs neither.

## What you get back

The run writes these files to `outputs/deliverables/`:

| File | What it holds |
|---|---|
| `forecast_summary.json` | The probability of success, and its Monte Carlo error (how much the number moves from simulation noise alone) |
| `forecast_report.md`, `.html` | The report, with numbered sources |
| `forecast_claim_ledger.md` | Each headline claim and its checker's verdict |
| `model/` | The model's inputs, the code an agent wrote, its results and the critiques |
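To get a feel for the size of the Monte Carlo error, here is a minimal sketch using the binomial standard error. It assumes the probability is the share of independent simulated trials that succeed. The skill may compute its error another way, and the function name and numbers are hypothetical.

```python
from math import sqrt


def monte_carlo_error(p, n_sims):
    """Hypothetical helper: binomial standard error of a simulated probability."""
    # Assumption: p is the share of n_sims independent draws that succeed.
    return sqrt(p * (1 - p) / n_sims)


# Made-up inputs: four times the simulations halves the error.
print(round(monte_carlo_error(0.6, 10_000), 4))  # 0.0049
print(round(monte_carlo_error(0.6, 40_000), 4))  # 0.0024
```

A small error of this kind says the simulation ran long enough. It does not say the model's inputs are right.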

To skip the report, add `Stop after phase: 4` under RUN SETTINGS. The forecast is then `pts_overall` (probability of technical success) in `outputs/work/project/sim/results.json`.
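A minimal sketch for reading that value, assuming `pts_overall` is a top-level key in the file. `read_pts` is a hypothetical name.

```python
import json
from pathlib import Path


def read_pts(run_dir):
    """Hypothetical helper: return pts_overall from a run's simulation results."""
    results = Path(run_dir).expanduser() / "outputs/work/project/sim/results.json"
    data = json.loads(results.read_text(encoding="utf-8"))
    # Assumption: pts_overall sits at the top level of the JSON object.
    return data["pts_overall"]
```

If `read_pts("~/trial-forecast")` raises `KeyError`, open the file and look for where the key is nested.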

## What to expect

Start with `test` to check your setup. Larger sizes take longer. A run can take from about an hour to most of a day.

| Size | Trial cards | Research questions | Model rounds |
|---|---|---|---|
| `test` | 3 | 2 | 1 |
| `small` (default) | 8 | up to 8 | up to 2 |
| `medium` | 15 | up to 48 | up to 3 |
| `full` | 25 | up to 128 | up to 3 |

Two runs on the same files give different numbers. For a decision that matters, run the skill more than once and compare. Give each repeat its own run folder, or it will resume the earlier run. The closing message lists papers the run wanted but could not find.
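One simple way to compare runs is to look at their spread and at whether they all point to the same decision. This sketch is one option, not the skill's method. The function name, the three estimates and the 0.5 threshold are hypothetical.

```python
from statistics import mean, stdev


def compare_runs(estimates, threshold):
    """Hypothetical helper: summarize two or more forecasts of the same trial."""
    above = [p >= threshold for p in estimates]
    return {
        "mean": round(mean(estimates), 3),
        "sd": round(stdev(estimates), 3),  # spread between runs
        "low": min(estimates),
        "high": max(estimates),
        # True when every run falls on the same side of the threshold.
        "same_decision": all(above) or not any(above),
    }


# Assumption: invented estimates and an invented go/no-go threshold.
print(compare_runs([0.52, 0.61, 0.58], threshold=0.5))
```

If the runs fall on both sides of your threshold, the forecast alone does not settle the decision.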

## Safety and privacy

- **Agents write and run code** on your computer, in the Claude Science sandbox. The sandbox and the folders you grant limit what that code can do. Grant your run folder only.
- **Text in your files can steer the agents.** Use sources you trust, and check claims against their sources. A `project.json` at the top of `uploads/` replaces the run's setup step, so remove any such file you did not put there on purpose.
- **Some limits are instructions only.** "Files only" is an instruction to the agents. So is keeping your question and background away from the steps that search the web. Nothing enforces either. To be sure, turn off research connectors in Settings > Connectors, and leave BACKGROUND as none if it is sensitive.
- **Where your data goes.** The skill's scripts write plain, unencrypted files to your run folder. What the agents read is sent to Anthropic ([how Claude Science works with your data](https://claude.com/docs/claude-science/how-claude-science-works-with-your-data)). A web search or connector you allow receives the agents' queries.
- **Background jobs.** When the workflow finishes, it stops its simulation jobs. If a session ends early, a job can keep running. Find it with `ps axww | grep "bg.py _run"` and stop it with `kill -- -PID`, where PID is the number in the first column. This also stops the simulation the job started.
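The minus sign in `kill -- -PID` signals a whole process group instead of one process. This sketch shows the effect on a harmless stand-in: a shell for the job and `sleep` for its simulation. It assumes the real job leads its own process group, as that command implies.

```python
import os
import signal
import subprocess

# Hypothetical stand-in job: a shell that starts a child and prints its PID.
# Assumption: the real job also leads its own process group.
job = subprocess.Popen(
    ["sh", "-c", "sleep 60 & echo $!; wait"],
    stdout=subprocess.PIPE,
    text=True,
    start_new_session=True,  # the shell's PID becomes the group id
)
child_pid = int(job.stdout.readline())
same_group = os.getpgid(child_pid) == job.pid

# Same effect as: kill -- -PID
os.killpg(job.pid, signal.SIGTERM)

# The pipe closes only once both the shell and its child have exited.
job.communicate(timeout=10)
print(same_group, job.returncode)
```

A plain `kill PID` would stop only the shell here and leave `sleep` running.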

## Dependencies

The skill installs nothing. Its scripts need only the Python 3 standard library. The model step needs numpy, scipy and pandas. Three packages are optional ([requirements.txt](requirements.txt)): matplotlib for figures, markdown for the HTML report, and pyarrow for Parquet input to `scripts/add_data.py`.
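To see which packages you still need, here is a minimal sketch. `missing` is a hypothetical name, and the check assumes you run it with the same Python that the Claude Science session uses.

```python
from importlib.util import find_spec

REQUIRED = ["numpy", "scipy", "pandas"]
OPTIONAL = ["matplotlib", "markdown", "pyarrow"]


def missing(names):
    """Hypothetical helper: return the packages this interpreter cannot find."""
    # find_spec locates a top-level package without importing it.
    return [name for name in names if find_spec(name) is None]


# Assumption: this interpreter is the one the session runs.
print("missing, required:", missing(REQUIRED))
print("missing, optional:", missing(OPTIONAL))
```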

## License

Apache 2.0. See [LICENSE.txt](LICENSE.txt).
